AWS Summit Seoul: Elevate Your Cloud With Claude

Please enter your information to book an appointment with the Claude API team.