Thank you for everything you ship. 6 months of Claude Max on us.

Open-source contributors keep the ecosystem running. The Claude for Open Source Program is our way of thanking you for all your hard work: 6 months of Claude Max 20x, free. Apply now.

Who should apply:

  • Maintainers and library authors: You maintain packages that others build on, with 500 or more dependent repos, 100 or more dependent packages, or 200,000 or more combined monthly downloads across any registry (npm, PyPI, crates.io, RubyGems, or similar)
  • Core contributors: You're a listed committer or maintainer on a recognized foundation or language project (CPython, Rust team, Node.js TSC, Apache PMC, CNCF, Kubernetes, Linux kernel, Django, Rails, or similar)
  • Active contributors: You've authored 100 or more pull requests that were merged in the last 12 months into repos you don't own
  • Community builders: One of your repos has had 20 or more unique external contributors with merged pull requests in the last 12 months
  • Critical infrastructure: At least one repo you maintain has an OpenSSF criticality score of 0.4 or above

Don't quite fit? If you maintain something the ecosystem quietly depends on, apply anyway and tell us about it.

How it works

Your complimentary subscription ends after the 6-month period, and we'll email you before it does. If you previously had a paid plan, that plan resumes at your prior rate unless you cancel; otherwise, your account returns to the free plan.

Read the Terms and Conditions.