Refer a customer to Anthropic
Submit the information for the organization you are referring.