Contact Anthropic’s Education team
Connect with us to learn more about how Anthropic partners with academic institutions
For students:
- Apply to be a Claude Campus Ambassador
- Sign up to be a Student Builder