Contact Anthropic
Thank you for your interest in the Claude Enterprise plan. We have received your request for access and would like to collect some additional information so we can best support your team.