Meet with us at Google Cloud Next

Meet Anthropic’s AI experts in our dedicated meeting spaces during Google Cloud Next. We’re excited to show you how Claude can enhance your business intelligence and accelerate end-to-end customer experiences.

Google Cloud Next: Elevate Your Cloud With Claude | Claude by Anthropic