Tell us about your use case

Claude helps payers modernize legacy systems, build agents for complex workflows, and reduce the cost of general and administrative (G&A) tasks, all with AI aligned to your organization’s values and compliance requirements.

Transform how your organization operates with Claude