Contact sales
Submit the details about your nonprofit below and we’ll reach out to you soon.