PE Partner program

We partner with private equity firms to drive Claude adoption and success across their portfolios. If your firm is actively investing in AI-powered value creation and wants to empower its portfolio companies with Claude, we'd love to hear from you.