Contact sales
Add your details and we’ll reach out to you soon.