Meet with our AI experts

Discover how Priority Tier gives your production workloads prioritized access to compute. We’ll help you optimize costs, eliminate capacity concerns, and achieve more predictable availability during periods of high demand.