Quantium
Refer a customer to Anthropic
Submit the information for the organization you are referring.