Tribe AI
Refer a customer to Anthropic
Submit the information for the organization you are referring.