Note: Eligibility is determined at Anthropic’s sole discretion. We consider multiple factors when evaluating VC partners, including but not limited to fund performance and market traction, maturity and scope of the fund’s AI investment strategy, and existing Claude adoption and integration among portfolio companies. Anthropic reserves the right to modify these criteria or reject any application without providing specific reasons for such determination.
Apply to the Anthropic VC partner program
We partner with venture capital firms that back fast-growing, AI-native startups. If your fund actively invests in founders building on AI and you want to connect your portfolio companies with Claude, we’d love to hear from you. Apply below to join the Anthropic VC Partner Program.
Who should apply: Venture capital firms that invest in AI-native startups across stages, with portfolio companies already building on or eager to adopt Claude.